# CLAUDE.md Management Plugin

Tools to maintain and improve CLAUDE.md files: audit their quality, capture session learnings, and keep project memory current.

## What It Does

The plugin provides two complementary tools, a skill and a command:

| | claude-md-improver (skill) | /revise-claude-md (command) |
|---|---|---|
| **Purpose** | Keep CLAUDE.md aligned with the codebase | Capture session learnings |
| **Triggered by** | Codebase changes | End of session |
| **Use when** | Doing periodic maintenance | A session revealed missing context |

## Usage

### Skill: claude-md-improver

Audits CLAUDE.md files against the current state of the codebase. Invoke it with a natural-language request such as:

```
"audit my CLAUDE.md files"
"check if my CLAUDE.md is up to date"
```

<img src="claude-md-improver-example.png" alt="CLAUDE.md improver showing quality scores and recommended updates" width="600">
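
As a rough idea of what drifting from the codebase can look like, here is a minimal sketch of one mechanical check: finding paths that a CLAUDE.md mentions but that no longer exist. This is not the skill's implementation. The helper `find_stale_paths`, the regex, and the sample files are hypothetical, and the sketch assumes paths are written in backticks relative to the CLAUDE.md that mentions them.

```python
import re
import tempfile
from pathlib import Path

# Assumption: paths are in backticks and have at least two segments, e.g. `src/app.py`.
PATH_RE = re.compile(r"`([\w.-]+(?:/[\w.-]+)+/?)`")


def find_stale_paths(repo_root: Path) -> dict:
    """Hypothetical helper: map each CLAUDE.md to referenced paths that do not exist."""
    stale = {}
    for doc in sorted(repo_root.rglob("CLAUDE.md")):
        refs = PATH_RE.findall(doc.read_text(encoding="utf-8"))
        # Assumption: references resolve relative to the directory holding this file.
        missing = [ref for ref in refs if not (doc.parent / ref).exists()]
        if missing:
            stale[doc.relative_to(repo_root).as_posix()] = missing
    return stale


# Build a throwaway repo (hypothetical files) with one valid and one stale reference.
with tempfile.TemporaryDirectory() as tmp:
    root = Path(tmp)
    (root / "src").mkdir()
    (root / "src" / "app.py").touch()
    (root / "CLAUDE.md").write_text(
        "Entry point: `src/app.py`. Config: `src/old_config.py`.\n",
        encoding="utf-8",
    )
    report = find_stale_paths(root)

print(report)  # {'CLAUDE.md': ['src/old_config.py']}
```

A check like this only catches broken references; it cannot tell whether the guidance itself is still accurate.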

### Command: /revise-claude-md

Captures learnings from the current session into CLAUDE.md. Run it at the end of a session:

```
/revise-claude-md
```

<img src="revise-claude-md-example.png" alt="Revise command capturing session learnings into CLAUDE.md" width="600">
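
One way to picture the kind of edit involved is merging new notes into CLAUDE.md without repeating ones already there. The sketch below is illustrative rather than how the command works: `add_learnings`, the `## Learnings` heading, and the sample notes are all hypothetical, and it assumes each learning is stored as a single bullet.

```python
def add_learnings(text: str, learnings: list, heading: str = "## Learnings") -> str:
    """Hypothetical helper: append unseen learnings as bullets under `heading`."""
    lines = text.splitlines()
    seen = {line.strip() for line in lines}

    # Keep only bullets that are not already in the file or earlier in the batch.
    new = []
    for item in learnings:
        bullet = f"- {item}"
        if bullet not in seen:
            seen.add(bullet)
            new.append(bullet)
    if not new:
        return text

    # Assumption: learnings live in their own level-2 section; create it if absent.
    if heading not in lines:
        lines += ["", heading]
    start = lines.index(heading)

    # The section ends at the next level-2 heading, or at the end of the file.
    end = next(
        (i for i in range(start + 1, len(lines)) if lines[i].startswith("## ")),
        len(lines),
    )
    # Step back over trailing blank lines so new bullets join the existing list.
    while end > start + 1 and not lines[end - 1].strip():
        end -= 1

    lines[end:end] = new
    return "\n".join(lines) + "\n"


# Hypothetical file contents and session notes; the first note is a duplicate.
before = "# Project\n\n## Learnings\n\n- Run tests from the repo root\n"
after = add_learnings(
    before,
    ["Run tests from the repo root", "Regenerate fixtures after schema changes"],
)
print(after)
```

Skipping exact duplicates makes the merge safe to repeat: applying the same notes twice leaves the text unchanged.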

## Author

Isabella He (isabella@anthropic.com)
