---
description: Update CLAUDE.md with learnings from this session
allowed-tools: Read, Edit, Glob
---

Review this session for learnings about working with Claude Code in this codebase, then update CLAUDE.md with the context that would make future Claude sessions more effective.

## Step 1: Reflect

What missing context would have helped Claude work more effectively? Consider:
- Bash commands that were used or discovered
- Code style patterns followed
- Testing approaches that worked
- Environment/configuration quirks
- Warnings or gotchas encountered

## Step 2: Find CLAUDE.md Files

```bash
find . -name "CLAUDE.md" -o -name ".claude.local.md" 2>/dev/null | head -20
```

Decide where each addition belongs:
- `CLAUDE.md` - Team-shared (checked into git)
- `.claude.local.md` - Personal/local only (gitignored)
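
A personal note stays private only if the local file is actually ignored. A minimal sketch of this decision, assuming it runs from the repo root and `.gitignore` lists the file on its own line; `pick_target`, `scope`, and the `team`/`personal` labels are hypothetical names:

```bash
# Hypothetical helper: print the file an addition belongs in.
# Reads the variable "scope" (hypothetical values: "team" or "personal").
pick_target() {
  if [ "$scope" = "team" ]; then
    echo "CLAUDE.md"
    return 0
  fi
  # Assumption: .gitignore lists the file on an exact line (glob patterns are not detected)
  if ! grep -qxF ".claude.local.md" .gitignore 2>/dev/null; then
    echo "warning: .claude.local.md is not listed in .gitignore" >&2
  fi
  echo ".claude.local.md"
}

scope="team"
pick_target  # prints CLAUDE.md
```

If the repo ignores the file through a pattern instead, `git check-ignore -q .claude.local.md` is the more reliable check.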

## Step 3: Draft Additions

**Keep it concise** - one line per concept. CLAUDE.md is loaded into the prompt, so every added line consumes context in future sessions.

Format: `<command or pattern>` - `<brief description>`

Avoid:
- Verbose explanations
- Obvious information
- One-off fixes unlikely to recur
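
A minimal sketch of the one-line format with a brevity check. It assumes the command is wrapped in backticks and the description is plain text; `format_entries`, the 100-character limit, and the `npm test` entry are hypothetical:

```bash
# Hypothetical helper: read "command<TAB>description" lines from stdin
# and print one formatted entry per line.
format_entries() {
  tab=$(printf '\t')
  while IFS="$tab" read -r cmd desc; do
    line="\`$cmd\` - $desc"
    # Assumption: entries over 100 characters count as too verbose and are skipped
    if [ "${#line}" -gt 100 ]; then
      echo "too long, shorten: $cmd" >&2
      continue
    fi
    printf '%s\n' "$line"
  done
}

# Hypothetical entry; prints: `npm test` - Run the unit tests
printf 'npm test\tRun the unit tests\n' | format_entries
```

A tab is used as the separator because commands often contain spaces and pipes.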

## Step 4: Show Proposed Changes

For each addition, show the target file, the reason, and the diff in this format:

````
### Update: ./CLAUDE.md

**Why:** [one-line reason]

```diff
+ [the addition - keep it brief]
```
````
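
A minimal sketch of filling in that template for one addition; `show_update`, its variables, and the sample values are hypothetical:

```bash
# Hypothetical helper: print one proposal from the variables "file", "why", and "entry".
show_update() {
  fence=$(printf '\140\140\140')  # three backticks (octal 140 is a backtick)
  printf '### Update: %s\n\n' "$file"
  printf '**Why:** %s\n\n' "$why"
  printf '%sdiff\n+ %s\n%s\n' "$fence" "$entry" "$fence"
}

# Hypothetical sample values
file="./CLAUDE.md"
why="The test command had to be rediscovered this session"
entry='`npm test` - Run the unit tests'
show_update
```

It only prints the proposal; no file is modified at this step.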

## Step 5: Apply with Approval

Ask the user whether to apply the proposed changes. Edit only the files they approve.
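
A minimal sketch of the approval gate, assuming entries are appended to a file that already ends with a newline; `apply_entry`, its variables, and the duplicate check are hypothetical additions for illustration:

```bash
# Hypothetical helper: append "entry" to "file" only when "approved" is "yes".
apply_entry() {
  if [ "$approved" != "yes" ]; then
    echo "skipped: $file"
    return 0
  fi
  # Assumption: an identical existing line means the entry is already recorded
  if grep -qxF -e "$entry" "$file" 2>/dev/null; then
    echo "already present: $file"
    return 0
  fi
  # Assumption: the file is missing, empty, or ends with a newline
  printf '%s\n' "$entry" >> "$file"
  echo "updated: $file"
}

# Hypothetical sample values
file="./CLAUDE.md"
entry='`npm test` - Run the unit tests'
approved="no"
apply_entry  # prints skipped: ./CLAUDE.md
```

Any answer other than an explicit "yes" leaves the file untouched. In practice, use the Edit tool so each entry lands under the most relevant heading rather than at the end of the file.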
