---
name: claude-md-improver
description: Audit and improve CLAUDE.md files in repositories. Use when the user asks to check, audit, update, improve, or fix CLAUDE.md files. Scans for all CLAUDE.md files, evaluates their quality against templates, outputs a quality report, then makes targeted updates. Also use when the user mentions "CLAUDE.md maintenance" or "project memory optimization".
tools: Read, Glob, Grep, Bash, Edit
---

# CLAUDE.md Improver

Audit, evaluate, and improve CLAUDE.md files across a codebase so that Claude Code works from accurate, current, and actionable project context.

**This skill can write to CLAUDE.md files.** After presenting a quality report and getting user approval, it updates CLAUDE.md files with targeted improvements.

## Workflow

### Phase 1: Discovery

Find all CLAUDE.md files in the repository:

```bash
find . -name "CLAUDE.md" -o -name ".claude.md" -o -name ".claude.local.md" 2>/dev/null | head -50
```

**File Types & Locations:**

| Type | Location | Purpose |
|------|----------|---------|
| Project root | `./CLAUDE.md` | Primary project context (checked into git, shared with team) |
| Local overrides | `./.claude.local.md` | Personal/local settings (gitignored, not shared) |
| Global defaults | `~/.claude/CLAUDE.md` | User-wide defaults across all projects |
| Package-specific | `./packages/*/CLAUDE.md` | Module-level context in monorepos |
| Subdirectory | Any nested location | Feature/domain-specific context |
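
A minimal sketch of labeling each discovered path with a type from this table, assuming paths are relative to the repository root as `find .` prints them. The helper name `classify_claude_md` and the path `./src/auth/CLAUDE.md` are hypothetical.

```bash
# Hypothetical helper: map a path to one of the types in the table.
classify_claude_md() {
  case "$1" in
    ./CLAUDE.md)               echo "Project root" ;;
    ./.claude.local.md)        echo "Local overrides" ;;
    "$HOME/.claude/CLAUDE.md") echo "Global defaults" ;;
    # In case patterns, * also matches /, so check the deeper path first.
    ./packages/*/*/CLAUDE.md)  echo "Subdirectory" ;;
    ./packages/*/CLAUDE.md)    echo "Package-specific" ;;
    ./*/*)                     echo "Subdirectory" ;;
  esac
}

# Example paths; ./src/auth is hypothetical.
for f in ./CLAUDE.md ./packages/api/CLAUDE.md ./src/auth/CLAUDE.md; do
  printf '%s\t%s\n' "$f" "$(classify_claude_md "$f")"
done
```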

**Note:** Claude automatically discovers CLAUDE.md files in parent directories, so a session started inside a monorepo package also picks up the root CLAUDE.md.
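
Because `find .` only searches downward, it misses files in parent directories. A minimal sketch of an upward walk follows; it approximates parent discovery for audit purposes and is not Claude Code's own lookup logic. The helper name `list_parent_claude_md` and the demo layout are hypothetical.

```bash
# Hypothetical helper: print each CLAUDE.md from a directory up to the filesystem root.
list_parent_claude_md() {
  dir=$(cd "$1" && pwd) || return 1
  while :; do
    if [ -f "${dir%/}/CLAUDE.md" ]; then
      echo "${dir%/}/CLAUDE.md"
    fi
    if [ "$dir" = "/" ]; then
      break
    fi
    dir=$(dirname "$dir")
  done
}

# Demo on a throwaway monorepo layout; the nearest file prints first.
demo=$(mktemp -d)
mkdir -p "$demo/packages/api"
touch "$demo/CLAUDE.md" "$demo/packages/api/CLAUDE.md"
list_parent_claude_md "$demo/packages/api"
rm -rf "$demo"
```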

### Phase 2: Quality Assessment

For each CLAUDE.md file, evaluate against quality criteria. See [references/quality-criteria.md](references/quality-criteria.md) for detailed rubrics.

**Quick Assessment Checklist:**

| Criterion | Weight | Check |
|-----------|--------|-------|
| Commands/workflows documented | High | Are build/test/deploy commands present? |
| Architecture clarity | High | Can Claude understand the codebase structure? |
| Non-obvious patterns | Medium | Are gotchas and quirks documented? |
| Conciseness | Medium | No verbose explanations or obvious info? |
| Currency | High | Does it reflect current codebase state? |
| Actionability | High | Are instructions executable, not vague? |

**Quality Scores:**
- **A (90-100)**: Comprehensive, current, actionable
- **B (70-89)**: Good coverage, minor gaps
- **C (50-69)**: Basic info, missing key sections
- **D (30-49)**: Sparse or outdated
- **F (0-29)**: Missing or severely outdated
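
A minimal sketch of turning the six criterion scores into a total and a grade, assuming the point maximums from the Phase 3 report format (20, 20, 15, 15, 15, 15). The helper name `score_and_grade` and the sample scores are hypothetical.

```bash
# Hypothetical helper. Arguments, in order: commands, architecture,
# non-obvious patterns, conciseness, currency, actionability.
score_and_grade() {
  total=$(( $1 + $2 + $3 + $4 + $5 + $6 ))
  if   [ "$total" -ge 90 ]; then grade=A
  elif [ "$total" -ge 70 ]; then grade=B
  elif [ "$total" -ge 50 ]; then grade=C
  elif [ "$total" -ge 30 ]; then grade=D
  else grade=F
  fi
  echo "$total/100 (Grade: $grade)"
}

# Made-up scores for illustration.
score_and_grade 18 15 10 12 13 14  # prints: 82/100 (Grade: B)
```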

### Phase 3: Quality Report Output

**ALWAYS output the quality report BEFORE making any updates.**

Format:

```
## CLAUDE.md Quality Report

### Summary
- Files found: X
- Average score: X/100
- Files needing update: X

### File-by-File Assessment

#### 1. ./CLAUDE.md (Project Root)
**Score: XX/100 (Grade: X)**

| Criterion | Score | Notes |
|-----------|-------|-------|
| Commands/workflows | X/20 | ... |
| Architecture clarity | X/20 | ... |
| Non-obvious patterns | X/15 | ... |
| Conciseness | X/15 | ... |
| Currency | X/15 | ... |
| Actionability | X/15 | ... |

**Issues:**
- [List specific problems]

**Recommended additions:**
- [List what should be added]

#### 2. ./packages/api/CLAUDE.md (Package-specific)
...
```
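
A minimal sketch of filling in the "Files found" and "Average score" lines of the Summary block from per-file scores. The helper name `summarize`, the `score path` input format, and the sample scores are hypothetical.

```bash
# Hypothetical helper: reads "score path" lines on stdin.
summarize() {
  awk '
    { n++; sum += $1 }
    END {
      printf "- Files found: %d\n", n
      # Adding 0.5 before %d truncates rounds to the nearest integer.
      printf "- Average score: %d/100\n", (n ? sum / n + 0.5 : 0)
    }'
}

# Made-up scores for illustration.
printf '%s\n' "82 ./CLAUDE.md" "45 ./packages/api/CLAUDE.md" | summarize
```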

### Phase 4: Targeted Updates

After outputting the quality report, ask the user for confirmation before updating any file.

**Update Guidelines (Critical):**

1. **Propose targeted additions only** - Focus on genuinely useful info:
   - Commands or workflows discovered during analysis
   - Gotchas or non-obvious patterns found in code
   - Package relationships that weren't clear
   - Testing approaches that work
   - Configuration quirks

2. **Keep it minimal** - Avoid:
   - Restating what's obvious from the code
   - Generic best practices already covered
   - One-off fixes unlikely to recur
   - Verbose explanations when a one-liner suffices

3. **Show diffs** - For each change, show:
   - Which CLAUDE.md file to update
   - The specific addition (as a diff or quoted block)
   - Brief explanation of why this helps future sessions
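
A minimal sketch of producing the diff for a proposed addition without touching the real file, assuming the addition goes at the end of the file. The helper name `preview_append` and the demo content are hypothetical.

```bash
# Hypothetical helper: show a unified diff for appending stdin to a file.
# The target file is only read; the proposal is written to a temp file.
preview_append() {
  proposed=$(mktemp)
  cat "$1" - > "$proposed"
  diff -u "$1" "$proposed" || true  # diff exits nonzero when the files differ
  rm -f "$proposed"
}

# Demo on a throwaway file.
demo=$(mktemp)
printf '# My Project\n' > "$demo"
printf '\n## Quick Start\n\nnpm install\n' | preview_append "$demo"
rm -f "$demo"
```

Working on a copy keeps the real file unchanged until the user approves.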

**Diff Format:**

````markdown
### Update: ./CLAUDE.md

**Why:** Build command was missing, causing confusion about how to run the project.

```diff
+ ## Quick Start
+
+ ```bash
+ npm install
+ npm run dev  # Start development server on port 3000
+ ```
```
````

### Phase 5: Apply Updates

After the user approves, apply the changes with the Edit tool. Preserve the structure of the existing content.
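
A minimal sketch of checking that an edit left existing lines intact, assuming a copy of the file was saved beforehand. The helper name `removed_lines` and the demo files are hypothetical.

```bash
# Hypothetical helper: count lines of $1 that were removed or changed in $2.
removed_lines() {
  # diff marks lines from the first file with "<"; grep -c exits 1 on a count of 0.
  diff "$1" "$2" | grep -c '^<' || true
}

# Demo: a pure addition removes nothing.
before=$(mktemp)
after=$(mktemp)
printf '# My Project\n## Commands\n' > "$before"
printf '# My Project\n## Commands\nnpm install\n' > "$after"
removed_lines "$before" "$after"  # prints: 0
rm -f "$before" "$after"
```

A nonzero count is not necessarily wrong (replacing a stale command changes a line), but it should match what the user approved.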

## Templates

See [references/templates.md](references/templates.md) for CLAUDE.md templates by project type.

## Common Issues to Flag

1. **Stale commands**: Build commands that no longer work
2. **Missing dependencies**: Required tools that are not mentioned
3. **Outdated architecture**: File structure that has changed since it was documented
4. **Missing environment setup**: Required env vars or config that are not documented
5. **Broken test commands**: Test commands that no longer match the test scripts
6. **Undocumented gotchas**: Non-obvious patterns not captured
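
Some of these issues can be screened mechanically. A minimal sketch for stale commands and missing env vars follows, assuming an npm project that reads config through `process.env`. Both helper names and the demo files are hypothetical, and the text matching is a heuristic, so treat hits as leads to confirm.

```bash
# Hypothetical helper: "npm run X" commands in $1 with no "X": key anywhere in $2.
stale_npm_scripts() {
  grep -oE 'npm run [A-Za-z0-9:_-]+' "$1" | awk '{print $3}' | sort -u |
    while read -r script; do
      grep -qF "\"$script\":" "$2" || echo "$script"
    done
}

# Hypothetical helper: process.env names used under directory $2 but absent from $1.
undocumented_env_vars() {
  grep -rhoE 'process\.env\.[A-Z_][A-Z0-9_]*' "$2" | sed 's/.*\.//' | sort -u |
    while read -r var; do
      grep -qw -- "$var" "$1" || echo "$var"
    done
}

# Demo on a throwaway project.
demo=$(mktemp -d)
mkdir "$demo/src"
printf 'npm run dev\nnpm run lint\nSet PORT first.\n' > "$demo/CLAUDE.md"
printf '{"scripts": {"dev": "node src/app.js"}}\n' > "$demo/package.json"
printf 'console.log(process.env.PORT, process.env.API_KEY);\n' > "$demo/src/app.js"
stale_npm_scripts "$demo/CLAUDE.md" "$demo/package.json"  # prints: lint
undocumented_env_vars "$demo/CLAUDE.md" "$demo/src"       # prints: API_KEY
rm -rf "$demo"
```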

## User Tips to Share

When presenting recommendations, remind users:

- **`#` key shortcut**: During a Claude session, press `#` to have Claude add what it has learned to CLAUDE.md
- **Keep it concise**: CLAUDE.md should be human-readable; dense is better than verbose
- **Actionable commands**: All documented commands should be copy-paste ready
- **Use `.claude.local.md`**: Keep personal preferences that are not shared with the team here, and add the file to `.gitignore`
- **Global defaults**: Put user-wide preferences in `~/.claude/CLAUDE.md`
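
A minimal sketch of adding `.claude.local.md` to `.gitignore` in a way that is safe to rerun. The helper name `ignore_local_md` is hypothetical, and it assumes its argument is the repository root.

```bash
# Hypothetical helper: add the entry only if that exact line is not already present.
ignore_local_md() {
  file="$1/.gitignore"
  touch "$file"
  if ! grep -qxF '.claude.local.md' "$file"; then
    # Finish an unterminated last line so the entry starts on its own line.
    if [ -n "$(tail -c 1 "$file")" ]; then
      echo >> "$file"
    fi
    echo '.claude.local.md' >> "$file"
  fi
}

# Demo: the second call changes nothing.
demo=$(mktemp -d)
ignore_local_md "$demo"
ignore_local_md "$demo"
cat "$demo/.gitignore"  # prints: .claude.local.md
rm -rf "$demo"
```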

## What Makes a Great CLAUDE.md

**Key principles:**
- Concise and human-readable
- Actionable commands that can be copy-pasted
- Project-specific patterns, not generic advice
- Non-obvious gotchas and warnings

**Recommended sections** (use only what's relevant):
- Commands (build, test, dev, lint)
- Architecture (directory structure)
- Key Files (entry points, config)
- Code Style (project conventions)
- Environment (required vars, setup)
- Testing (commands, patterns)
- Gotchas (quirks, common mistakes)
- Workflow (when to do what)
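
A minimal sketch of listing which of these sections a file lacks, assuming its headings start with the names above (case-insensitive). The helper name `missing_sections` and the demo file are hypothetical.

```bash
# Hypothetical helper: print recommended section names with no matching heading.
missing_sections() {
  for s in Commands Architecture "Key Files" "Code Style" \
           Environment Testing Gotchas Workflow; do
    grep -qiE "^#+ +$s" "$1" || echo "$s"
  done
}

# Demo on a throwaway file that covers two of the sections.
demo=$(mktemp)
printf '# My Project\n## Commands\n## Testing\n' > "$demo"
missing_sections "$demo"
rm -f "$demo"
```

A missing heading is only a prompt to check relevance; it is not a reason to add an empty section.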
