# CLAUDE.md Quality Criteria

## Scoring Rubric

### 1. Commands/Workflows (20 points)

**20 points**: All essential commands documented with context
- Build, test, lint, deploy commands present
- Development workflow clear
- Common operations documented

**15 points**: Most commands present, some missing context

**10 points**: Basic commands only, no workflow

**5 points**: Few commands, many missing

**0 points**: No commands documented
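
The coverage part of this criterion (build, test, lint, deploy) can be pre-screened mechanically. This is a minimal sketch: the function name and keyword patterns are assumptions to tune per stack, and it assumes commands are wrapped in balanced backticks.

```python
import re

# Assumption: illustrative keywords per category; adjust for the project's tooling.
CATEGORY_PATTERNS = {
    "build": r"\b(build|compile)\b",
    "test": r"\b(test|pytest)\b",
    "lint": r"\b(lint|eslint|ruff)\b",
    "deploy": r"\b(deploy|release|publish)\b",
}


def missing_command_categories(markdown: str) -> list[str]:
    """Hypothetical helper: list categories with no matching command in code spans."""
    # One or more backticks on each side matches both inline spans and fenced blocks.
    spans = re.findall(r"`+([^`]+)`+", markdown)
    return [
        name
        for name, pattern in CATEGORY_PATTERNS.items()
        if not any(re.search(pattern, span) for span in spans)
    ]


sample = "Run `npm run build` to build and `npm test` before you deploy."
print(missing_command_categories(sample))  # ['lint', 'deploy']
```

Only code spans count, so mentioning "deploy" in prose does not satisfy the check. Whether the workflow is clear still needs a human read.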

### 2. Architecture Clarity (20 points)

**20 points**: Clear codebase map
- Key directories explained
- Module relationships documented
- Entry points identified
- Data flow described where relevant

**15 points**: Good structure overview, minor gaps

**10 points**: Basic directory listing only

**5 points**: Vague or incomplete description of the structure

**0 points**: No architecture info
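
One way to spot gaps in the codebase map is to list top-level directories the file never mentions. A rough sketch, assuming directories are written with a trailing slash (such as `src/`); the ignore list, function name, and sample layout are hypothetical.

```python
import tempfile
from pathlib import Path

# Assumption: generated or vendored directories that need no explanation.
IGNORED = {"node_modules", "dist", "build", "__pycache__"}


def undocumented_dirs(repo: Path, markdown: str) -> list[str]:
    """Hypothetical helper: top-level directories not mentioned as 'name/'."""
    return sorted(
        entry.name
        for entry in repo.iterdir()
        if entry.is_dir()
        and not entry.name.startswith(".")  # skip hidden directories such as .git
        and entry.name not in IGNORED
        and f"{entry.name}/" not in markdown
    )


# Build a throwaway repo layout to demonstrate the check.
with tempfile.TemporaryDirectory() as tmp:
    repo = Path(tmp)
    for name in ("src", "scripts", "node_modules", ".git"):
        (repo / name).mkdir()
    gaps = undocumented_dirs(repo, "Application code lives in `src/`.")

print(gaps)  # ['scripts']
```

An empty result only shows that directories are named, which a bare listing (10 points) also achieves; module relationships and data flow must be judged by reading.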

### 3. Non-Obvious Patterns (15 points)

**15 points**: Gotchas and quirks captured
- Known issues documented
- Workarounds explained
- Edge cases noted
- "Why we do it this way" for unusual patterns

**10 points**: Some patterns documented

**5 points**: Minimal pattern documentation

**0 points**: No patterns or gotchas

### 4. Conciseness (15 points)

**15 points**: Dense, valuable content
- No filler or obvious info
- Each line adds value
- No redundancy with code comments

**10 points**: Mostly concise, some padding

**5 points**: Verbose in places

**0 points**: Mostly filler or restates obvious code

### 5. Currency (15 points)

**15 points**: Reflects current codebase
- Commands work as documented
- File references point to existing paths
- Tech stack and versions match what the project uses

**10 points**: Mostly current, minor staleness

**5 points**: Several outdated references

**0 points**: Severely outdated
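
Stale file references are the easiest part of currency to detect automatically. A minimal sketch, assuming paths appear in inline code spans, contain a `/`, and are relative to the repository root; the function name and sample paths are hypothetical.

```python
import re
import tempfile
from pathlib import Path


def stale_paths(repo: Path, markdown: str) -> list[str]:
    """Hypothetical helper: path-like code spans that do not exist under repo."""
    spans = re.findall(r"`([^`\n]+)`", markdown)
    # Assumption: a path has a slash and is not a command, URL, or glob.
    candidates = [
        span
        for span in spans
        if "/" in span and " " not in span and "://" not in span and "*" not in span
    ]
    return [span for span in candidates if not (repo / span).exists()]


doc = "Entry point: `src/main.py`. Config: `config/old.yaml`. Run `make test`."

# Create only one of the two referenced files.
with tempfile.TemporaryDirectory() as tmp:
    repo = Path(tmp)
    (repo / "src").mkdir()
    (repo / "src" / "main.py").touch()
    stale = stale_paths(repo, doc)

print(stale)  # ['config/old.yaml']
```

Expect some false positives (scoped package names, branch names), so review each hit before deducting points.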

### 6. Actionability (15 points)

**15 points**: Instructions are executable
- Commands can be copy-pasted and run as written
- Steps are concrete
- Paths exist in the repository

**10 points**: Mostly actionable, a few steps need interpretation

**5 points**: Some vague instructions

**0 points**: Vague or theoretical
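
The copy-paste test can be approximated without executing anything by looking for unfilled placeholders and executables missing from `PATH`. This is a sketch; the placeholder styles, the function name, and `hypothetical-cli` are assumptions.

```python
import re
import shlex
import shutil

# Assumption: placeholders look like <name> or YOUR_SOMETHING.
PLACEHOLDER = re.compile(r"<[\w-]+>|\bYOUR_\w+")


def command_problems(command: str) -> list[str]:
    """Hypothetical helper: reasons a command may not run as written."""
    problems = []
    if PLACEHOLDER.search(command):
        problems.append("unresolved placeholder")
    try:
        tokens = shlex.split(command)
    except ValueError:  # raised for an unclosed quote or a trailing backslash
        return problems + ["unbalanced quoting"]
    # shutil.which returns None when no matching executable is found.
    if tokens and shutil.which(tokens[0]) is None:
        problems.append(f"{tokens[0]} not found on PATH")
    return problems


# 'hypothetical-cli' is a made-up tool name used for illustration.
print(command_problems("hypothetical-cli deploy <env>"))
```

The result depends on the machine it runs on, and shell builtins or leading `VAR=value` assignments can be flagged incorrectly.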

## Assessment Process

1. Read the CLAUDE.md file completely
2. Cross-reference with actual codebase:
   - Run documented commands (mentally or actually)
   - Check if referenced files exist
   - Verify architecture descriptions
3. Score each criterion
4. Calculate total and assign grade
5. List specific issues found
6. Propose concrete improvements
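
The scoring and totaling steps can be sketched as follows. The per-criterion maxima and 5-point tiers come from the rubric, and the letter-grade cutoffs come from the quality scores in the skill's SKILL.md; the dictionary keys, function name, and sample scores are illustrative.

```python
# Maximum points per criterion, from the rubric (they sum to 100).
MAX_POINTS = {
    "commands": 20,
    "architecture": 20,
    "patterns": 15,
    "conciseness": 15,
    "currency": 15,
    "actionability": 15,
}

# Grade cutoffs from SKILL.md as (minimum total, grade), highest first.
GRADE_BANDS = [(90, "A"), (70, "B"), (50, "C"), (30, "D"), (0, "F")]


def total_and_grade(scores: dict[str, int]) -> tuple[int, str]:
    """Hypothetical helper: validate scores against the tiers, then total and grade."""
    if scores.keys() != MAX_POINTS.keys():
        raise ValueError("score every criterion exactly once")
    for name, value in scores.items():
        # Valid tiers run from 0 to the maximum in steps of 5.
        if value not in range(0, MAX_POINTS[name] + 1, 5):
            raise ValueError(f"{name}: {value} is not a rubric tier")
    total = sum(scores.values())
    grade = next(letter for cutoff, letter in GRADE_BANDS if total >= cutoff)
    return total, grade


example = {
    "commands": 15,
    "architecture": 20,
    "patterns": 10,
    "conciseness": 15,
    "currency": 10,
    "actionability": 10,
}
print(total_and_grade(example))  # (80, 'B')
```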

## Red Flags

- Commands that would fail (wrong paths, missing dependencies)
- References to deleted files/folders
- Outdated tech versions
- Template text copied in without customization
- Generic advice that could apply to any project
- "TODO" items that were never completed
- Duplicate info across multiple CLAUDE.md files
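
Two of these flags, leftover TODOs and duplicated content, lend themselves to a simple line scan. A minimal sketch using exact line matching; the function name, length threshold, and sample files are assumptions.

```python
from collections import defaultdict

# Assumption: shorter lines (headings, separators) repeat legitimately.
MIN_LENGTH = 20


def scan_red_flags(
    files: dict[str, str],
) -> tuple[list[tuple[str, int]], dict[str, list[str]]]:
    """Hypothetical helper: return TODO locations and lines shared across files."""
    todos = []
    seen = defaultdict(set)  # line text -> paths containing it
    for path, text in files.items():
        for number, line in enumerate(text.splitlines(), start=1):
            stripped = line.strip()
            if "TODO" in stripped:
                todos.append((path, number))
            if len(stripped) >= MIN_LENGTH:
                seen[stripped].add(path)
    duplicates = {line: sorted(paths) for line, paths in seen.items() if len(paths) > 1}
    return todos, duplicates


todos, duplicates = scan_red_flags({
    "CLAUDE.md": "Run `make test` before committing.\nTODO: document deploy",
    "api/CLAUDE.md": "# API\nRun `make test` before committing.",
})
print(todos)  # [('CLAUDE.md', 2)]
print(duplicates)
```

Exact matching misses paraphrased duplicates, and the scan cannot tell an abandoned TODO from a recent one; version history can help with the latter.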
