# CLAUDE.md Templates

## Key Principles

- **Concise**: Dense, human-readable content; one line per concept when possible
- **Actionable**: Commands should be copy-paste ready
- **Project-specific**: Document patterns unique to this project, not generic advice
- **Current**: All information should reflect the actual state of the codebase

---

## Recommended Sections

Include only the sections relevant to the project and omit the rest.

### Commands

Document the essential commands for working with the project.

```markdown
## Commands

| Command | Description |
|---------|-------------|
| `<install command>` | Install dependencies |
| `<dev command>` | Start development server |
| `<build command>` | Production build |
| `<test command>` | Run tests |
| `<lint command>` | Lint/format code |
```
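
Filled in for a hypothetical Node.js project, the table might look like the sketch here. The script names (`dev`, `build`, `test`, `lint`) are assumptions; the real ones come from the `scripts` field of the project's `package.json`.

```markdown
## Commands

<!-- Hypothetical: assumes dev, build, test, and lint scripts exist in package.json -->

| Command | Description |
|---------|-------------|
| `npm install` | Install dependencies |
| `npm run dev` | Start development server |
| `npm run build` | Production build |
| `npm test` | Run tests |
| `npm run lint` | Lint/format code |
```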

### Architecture

Describe the project structure so Claude understands where things live.

````markdown
## Architecture

```
<root>/
  <dir>/    # <purpose>
  <dir>/    # <purpose>
  <dir>/    # <purpose>
```
````
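
One possible filled-in version, assuming a hypothetical web service; every directory name here is invented for illustration. The comments state what each directory is for rather than repeating its name.

````markdown
## Architecture

<!-- Hypothetical layout: replace with the project's real directories -->

```
src/
  routes/      # HTTP handlers, one file per resource
  services/    # Business logic; must not import from routes/
  db/          # Schema, migrations, and query helpers
```
````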

### Key Files

List the files Claude should know about (entry points or central configuration, for example), each with a short purpose.

```markdown
## Key Files

- `<path>` - <purpose>
- `<path>` - <purpose>
```
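
A minimal sketch for a hypothetical TypeScript service; the paths are assumptions, not a prescribed layout.

```markdown
## Key Files

<!-- Hypothetical paths -->

- `src/index.ts` - Entry point; wires up routes and starts the server
- `src/config.ts` - Reads and validates environment variables at startup
- `src/db/schema.ts` - Source of truth for table definitions
```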

### Code Style

Document project-specific coding conventions.

```markdown
## Code Style

- <convention>
- <convention>
- <preference over alternative>
```
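
To illustrate what "project-specific" can mean here, this sketch lists conventions for a hypothetical codebase. The `AppError` class and the file paths are invented.

```markdown
## Code Style

<!-- Hypothetical conventions; AppError and the paths are invented -->

- Throw `AppError` (from `src/errors.ts`) instead of a bare `Error`
- Database access goes through `src/db/`, never directly from route handlers
- Prefer named exports over default exports
```

Each line records a choice Claude could not safely guess, unlike generic advice such as "write clean code".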

### Environment

Document required environment variables and setup.

```markdown
## Environment

Required:
- `<VAR_NAME>` - <purpose>
- `<VAR_NAME>` - <purpose>

Setup:
- <setup step>
```
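
A sketch for a hypothetical app backed by a database. The variable names, the `.env.example` file, and the `db:migrate` script are all assumptions.

```markdown
## Environment

<!-- Hypothetical variables, files, and scripts -->

Required:
- `DATABASE_URL` - Connection string for the local database
- `SESSION_SECRET` - Signs session cookies; any random string works locally

Setup:
- Copy the example file: `cp .env.example .env`
- Apply migrations: `npm run db:migrate`
```

Listing names and purposes, rather than values, keeps secrets out of the file.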

### Testing

Document the testing approach and the commands that run each kind of test.

```markdown
## Testing

- `<test command>` - <what it tests>
- <testing convention or pattern>
```
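
As a rough example, a hypothetical project with separate unit and end-to-end suites might document them like this. The `test:e2e` script, the file naming pattern, and the helper path are assumptions.

```markdown
## Testing

<!-- Hypothetical scripts and conventions -->

- `npm test` - Unit tests; no external services needed
- `npm run test:e2e` - End-to-end tests; requires the dev server to be running
- Tests sit next to the source file as `*.test.ts`
- Build fixtures with the helpers in `test/factories.ts` rather than inline objects
```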

### Gotchas

Document non-obvious patterns, quirks, and warnings.

```markdown
## Gotchas

- <non-obvious thing that causes issues>
- <ordering dependency or prerequisite>
- <common mistake to avoid>
```
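
The sketch here fills in each placeholder for a hypothetical project; the `codegen` script, the paths, and the behaviors described are invented.

```markdown
## Gotchas

<!-- Hypothetical project quirks -->

- Timestamps are stored in UTC; convert to local time only in the UI layer
- Run `npm run codegen` before `npm run build`, or the generated types are missing
- Do not edit `src/generated/` by hand; codegen overwrites it
```

Stating the consequence along with the rule helps Claude recognize the symptom when it appears.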

### Workflow

Document when to take specific development steps and which approach the project prefers.

```markdown
## Workflow

- <when to do X>
- <preferred approach for Y>
```
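
A minimal sketch for a hypothetical team; the `db:generate` script, the schema path, and the branch policy are assumptions.

```markdown
## Workflow

<!-- Hypothetical workflow rules -->

- After changing `src/db/schema.ts`, run `npm run db:generate` and commit the new migration
- Run `npm run lint` and `npm test` before committing
- Branch from `main` and open a pull request rather than pushing to `main` directly
```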

---

## Template: Project Root (Minimal)

````markdown
# <Project Name>

<One-line description>

## Commands

| Command | Description |
|---------|-------------|
| `<command>` | <description> |

## Architecture

```
<structure>
```

## Gotchas

- <gotcha>
````
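
To show roughly how short a complete file can be, this sketch fills in the minimal template for a hypothetical Python CLI. The project name `logslice`, its layout, and its gotcha are invented.

````markdown
<!-- Hypothetical project: all names and paths are invented -->

# logslice

CLI that filters log files by time range.

## Commands

| Command | Description |
|---------|-------------|
| `pip install -e .` | Install in editable mode |
| `python -m pytest` | Run tests |

## Architecture

```
logslice/
  cli.py       # Argument parsing and output
  parsers/     # One module per supported log format
tests/         # Mirrors the logslice/ layout
```

## Gotchas

- New parsers must be registered in `logslice/parsers/__init__.py` or the CLI ignores them
````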

---

## Template: Project Root (Comprehensive)

````markdown
# <Project Name>

<One-line description>

## Commands

| Command | Description |
|---------|-------------|
| `<command>` | <description> |

## Architecture

```
<structure with descriptions>
```

## Key Files

- `<path>` - <purpose>

## Code Style

- <convention>

## Environment

- `<VAR>` - <purpose>

## Testing

- `<command>` - <scope>

## Gotchas

- <gotcha>
````

---

## Template: Package/Module

Use this template for a package inside a monorepo or for a distinct module.

````markdown
# <Package Name>

<Purpose of this package>

## Usage

```
<import/usage example>
```

## Key Exports

- `<export>` - <purpose>

## Dependencies

- `<dependency>` - <why needed>

## Notes

- <important note>
````
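
One way this could look for a hypothetical shared package. The package names (`@acme/money`, `@acme/locale`) and the exports are invented for illustration.

````markdown
<!-- Hypothetical package: names and exports are invented -->

# @acme/money

Currency arithmetic and formatting shared by the web and API packages.

## Usage

```
import { formatPrice } from "@acme/money";

const label = formatPrice(1999, "USD");
```

## Key Exports

- `formatPrice` - Formats an amount in minor units (such as cents) for display
- `addAmounts` - Sums amounts; throws if the currencies differ

## Dependencies

- `@acme/locale` - Supplies the active locale for formatting

## Notes

- Amounts are integers in minor units; never pass floating-point values
````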

---

## Template: Monorepo Root

```markdown
# <Monorepo Name>

<Description>

## Packages

| Package | Description | Path |
|---------|-------------|------|
| `<name>` | <purpose> | `<path>` |

## Commands

| Command | Description |
|---------|-------------|
| `<command>` | <description> |

## Cross-Package Patterns

- <shared pattern>
- <generation/sync pattern>
```
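
A sketch for a hypothetical monorepo, assuming pnpm workspaces. The package names, paths, and scripts (`build`, `dev`, `codegen`) are assumptions.

```markdown
<!-- Hypothetical pnpm workspace: names, paths, and scripts are invented -->

# acme

Web storefront and API that share a common schema.

## Packages

| Package | Description | Path |
|---------|-------------|------|
| `@acme/web` | Storefront UI | `apps/web` |
| `@acme/api` | HTTP API | `apps/api` |
| `@acme/schema` | Shared types and validation | `packages/schema` |

## Commands

| Command | Description |
|---------|-------------|
| `pnpm install` | Install dependencies for all packages |
| `pnpm -r run build` | Build every package that has a build script |
| `pnpm --filter @acme/web run dev` | Start the storefront dev server |

## Cross-Package Patterns

- Shared types live in `@acme/schema`; apps never import from each other
- After editing `@acme/schema`, run `pnpm --filter @acme/schema run codegen`
```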

---

## Update Principles

When updating any CLAUDE.md:

1. **Be specific**: Use actual file paths and real commands from this project
2. **Be current**: Verify information against the actual codebase
3. **Be brief**: Keep to one line per concept when possible
4. **Be useful**: Keep only what would help a new Claude session understand the project
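
Applied to a single entry, these principles might turn a generic note into a specific one. In this sketch the `test:integration` script and the `db` Compose service are hypothetical.

```markdown
<!-- Before: generic, with no command or prerequisite -->

- Make sure to test your changes thoroughly. Some tests need extra setup.

<!-- After: hypothetical script and service names -->

- `npm run test:integration` needs the database running: `docker compose up -d db`
```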
