# CLAUDE.md Update Guidelines

## Core Principle

Only add information that will help future Claude sessions. CLAUDE.md takes up space in a limited context window, so every line must earn its place.

## What TO Add

### 1. Commands/Workflows Discovered

```markdown
## Build

- `npm run build:prod` - Full production build with optimization
- `npm run build:dev` - Fast dev build (no minification)
```

Why: Saves future sessions from rediscovering these commands.
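
One way to seed such a list is to draft it from `package.json`. This is a minimal sketch, assuming an npm project; `draftCommandLines` and the sample script bodies are hypothetical.

```typescript
// Hypothetical helper: turn package.json scripts into draft CLAUDE.md bullets.
function draftCommandLines(packageJson: string): string[] {
  const parsed = JSON.parse(packageJson) as { scripts?: Record<string, string> };
  const scripts = parsed.scripts ?? {};
  // Show the raw script body as a placeholder until a real description is written.
  return Object.keys(scripts).map(
    (script) => "- `npm run " + script + "` - runs: " + scripts[script]
  );
}

// Assumed sample input; a real project's scripts will differ.
const draftLines = draftCommandLines(
  JSON.stringify({ scripts: { "build:prod": "webpack --mode production" } })
);
console.log(draftLines.join("\n"));
```

Treat the output as a draft: keep only the commands worth documenting and replace each script body with a short purpose.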

### 2. Gotchas and Non-Obvious Patterns

```markdown
## Gotchas

- Tests must run sequentially (`--runInBand`) due to shared DB state
- `yarn.lock` is authoritative; delete `node_modules` and reinstall if deps mismatch
```

Why: Prevents future sessions from repeating the same debugging.

### 3. Package Relationships

```markdown
## Dependencies

The `auth` module depends on `crypto` being initialized first.
Import order matters in `src/bootstrap.ts`.
```

Why: Captures architecture knowledge that isn't obvious from the code.
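
A minimal sketch of the kind of ordering dependency this note guards against. `AppState`, `initCrypto`, `initAuth`, and `bootstrap` are hypothetical stand-ins, and explicit init steps replace real import side effects.

```typescript
// Hypothetical state shared by the init steps.
interface AppState {
  cryptoReady: boolean;
  authReady: boolean;
}

type InitStep = (state: AppState) => void;

const initCrypto: InitStep = (state) => {
  state.cryptoReady = true;
};

const initAuth: InitStep = (state) => {
  // The dependency is enforced only at runtime; the types don't reveal it.
  if (!state.cryptoReady) throw new Error("crypto must be initialized before auth");
  state.authReady = true;
};

// Runs the steps in the given order, standing in for import order.
function bootstrap(steps: InitStep[]): AppState {
  const state: AppState = { cryptoReady: false, authReady: false };
  steps.forEach((step) => step(state));
  return state;
}

console.log(bootstrap([initCrypto, initAuth])); // succeeds; the reverse order throws
```

Both orders type-check, which is why a one-line note about the required order is worth keeping.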

### 4. Testing Approaches That Worked

```markdown
## Testing

- API endpoints: Use `supertest` with the test helper in `tests/setup.ts`
- Mocking: Factory functions in `tests/factories/` (not inline mocks)
```

Why: Points future sessions to testing patterns already proven in this project.
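
For reference, a factory function like those mentioned above might look like this minimal sketch; the `User` shape and `makeUser` are hypothetical.

```typescript
// Hypothetical domain type; the fields are assumptions.
interface User {
  id: number;
  email: string;
  role: "admin" | "member";
}

let nextUserId = 1;

// Hypothetical factory: unique defaults, with per-test overrides applied last.
function makeUser(overrides: Partial<User> = {}): User {
  const id = nextUserId++;
  return { id, email: `user${id}@example.com`, role: "member", ...overrides };
}

// A test states only the field it cares about.
const adminUser = makeUser({ role: "admin" });
console.log(adminUser);
```

Unlike inline mocks, the defaults live in one place, so a new required field means one edit instead of many.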

### 5. Configuration Quirks

```markdown
## Config

- `NEXT_PUBLIC_*` vars must be set at build time, not runtime
- Redis connection URL requires the `?family=0` suffix for IPv6
```

Why: Records environment-specific knowledge that is hard to infer from the code.
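
The `NEXT_PUBLIC_*` quirk exists because those values are inlined into the client bundle during the build. The sketch below imitates that with a regex substitution, which is a simplification and not how Next.js implements it; `inlinePublicEnv`, `NEXT_PUBLIC_API_URL`, and the URL are hypothetical.

```typescript
// Hypothetical, simplified model of build-time inlining (not the Next.js implementation).
function inlinePublicEnv(source: string, buildEnv: Record<string, string>): string {
  return source.replace(
    /process\.env\.(NEXT_PUBLIC_\w+)/g,
    // Swap each known reference for a string literal; leave unknown ones untouched.
    (match: string, key: string) =>
      key in buildEnv ? JSON.stringify(buildEnv[key]) : match
  );
}

// Assumed variable name and URL, for illustration only.
const bundledSource = inlinePublicEnv("fetch(process.env.NEXT_PUBLIC_API_URL)", {
  NEXT_PUBLIC_API_URL: "https://staging.example.com",
});
console.log(bundledSource); // fetch("https://staging.example.com")
```

Once the value is a literal in the output, changing the variable at runtime has no effect until the next build.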

## What NOT to Add

### 1. Obvious Code Info

Bad:
```markdown
The `UserService` class handles user operations.
```

The class name already tells us this.

### 2. Generic Best Practices

Bad:
```markdown
Always write tests for new features.
Use meaningful variable names.
```

This is universal advice, not project-specific.

### 3. One-Off Fixes

Bad:
```markdown
We fixed a bug in commit abc123 where the login button didn't work.
```

The bug is fixed and won't recur, so the note only clutters the file.

### 4. Verbose Explanations

Bad:
```markdown
The authentication system uses JWT tokens. JWT (JSON Web Tokens) are
an open standard (RFC 7519) that defines a compact and self-contained
way for securely transmitting information between parties as a JSON
object. In our implementation, we use the HS256 algorithm which...
```

Good:
```markdown
Auth: JWT with HS256, tokens in `Authorization: Bearer <token>` header.
```

## Diff Format for Updates

Present each suggested change in three steps:

### 1. Identify the File

```
File: ./CLAUDE.md
Section: Commands (new section after ## Architecture)
```

### 2. Show the Change

```diff
 ## Architecture
 ...

+## Commands
+
+| Command | Purpose |
+|---------|---------|
+| `npm run dev` | Dev server with HMR |
+| `npm run build` | Production build |
+| `npm test` | Run test suite |
```

### 3. Explain Why

> **Why this helps:** The build commands weren't documented, causing
> confusion about how to run the project. This saves future sessions
> from needing to inspect `package.json`.
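
The three steps above can be sketched as a single formatter, assuming addition-only changes; `Suggestion` and `renderSuggestion` are hypothetical names.

```typescript
// Hypothetical shape of one suggested change (additions only).
interface Suggestion {
  file: string;
  section: string;
  context: string[]; // existing lines shown above the addition
  added: string[]; // new lines to insert
  why: string;
}

// Hypothetical formatter: location, then diff, then rationale.
function renderSuggestion(s: Suggestion): string {
  const fence = "`".repeat(3);
  return [
    "File: " + s.file,
    "Section: " + s.section,
    "",
    fence + "diff",
    ...s.context.map((line) => " " + line), // context lines start with a space
    ...s.added.map((line) => "+" + line), // added lines start with a plus
    fence,
    "",
    "> **Why this helps:** " + s.why,
  ].join("\n");
}

const rendered = renderSuggestion({
  file: "./CLAUDE.md",
  section: "Commands",
  context: ["## Architecture"],
  added: ["## Commands"],
  why: "The build commands weren't documented.",
});
console.log(rendered);
```

Making `why` a required field means a change can't be rendered without its justification.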

## Validation Checklist

Before finalizing an update, verify:

- [ ] Each addition is project-specific
- [ ] No generic advice or obvious info
- [ ] Commands are tested and work
- [ ] File paths are accurate
- [ ] A new Claude session would find this helpful
- [ ] The info is expressed as concisely as possible
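
The command and file-path checks can be partly automated. This is a minimal sketch, assuming commands and paths appear in inline code spans; `findStaleReferences`, its `pathExists` callback, and the sample names `deploy` and `src/old.ts` are hypothetical.

```typescript
// Hypothetical checker: flags unknown npm scripts and missing paths in inline code spans.
function findStaleReferences(
  markdown: string,
  scripts: string[],
  pathExists: (path: string) => boolean
): string[] {
  const problems: string[] = [];
  const spanPattern = /`([^`\n]+)`/g;
  let match: RegExpExecArray | null;
  while ((match = spanPattern.exec(markdown)) !== null) {
    const span = match[1];
    const run = /^npm run (\S+)/.exec(span);
    if (run) {
      if (scripts.indexOf(run[1]) === -1) problems.push("unknown script: " + run[1]);
    } else if (/^[\w.-]+(\/[\w.-]*)+$/.test(span) && !pathExists(span)) {
      // Assumption: a span with a slash and no spaces is a file path.
      problems.push("missing path: " + span);
    }
  }
  return problems;
}

// Assumed sample inputs, with a stub in place of a real filesystem lookup.
const staleRefs = findStaleReferences(
  "Run `npm run build`, then `npm run deploy`. See `src/bootstrap.ts` and `src/old.ts`.",
  ["build"],
  (path) => path === "src/bootstrap.ts"
);
console.log(staleRefs);
```

This only confirms that a script is defined, not that it works, so still run each command. The remaining checklist items need judgment.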
